Configuration and multi-file skills

Lesson 3 · 10 min

In this lesson

By the end, you’ll be able to:
  • Configure advanced skill metadata fields including allowed-tools and model
  • Write effective skill descriptions that reliably trigger on the right requests
  • Use allowed-tools to pre-approve the tools a skill needs without limiting Claude to them
  • Organize complex skills using progressive disclosure and multi-file structures

Configuration and multi-file skills · 4 min

Summary

This video covers four advanced techniques: using the full set of metadata fields, writing descriptions that trigger reliably, pre-approving the tools a skill needs, and organizing larger skills across multiple files with progressive disclosure. You'll learn how to keep your skills efficient while still supporting complex use cases.

Key takeaways

  • name and description are required; allowed-tools and model are optional
  • A good description answers two questions: What does the skill do? When should Claude use it?
  • allowed-tools pre-approves the listed tools while the skill is active, so Claude can use them without asking; it doesn't restrict Claude to those tools
  • Progressive disclosure: keep SKILL.md under 500 lines and link to supporting files (references, scripts, assets) that Claude reads only when needed
  • Scripts run without loading their contents into context, so only their output consumes tokens

A basic skill works with just a name and description, but a few advanced techniques can make your skills much more effective in Claude Code. Let's walk through the key fields, best practices for descriptions, tool permissions, and how to structure larger skills.

Skill Metadata Fields

The agent skills open standard defines the core fields in the SKILL.md frontmatter, and Claude Code adds a few of its own, such as model. Two are required, and the rest are optional:

  • name (required) — Identifies your skill. Use lowercase letters, numbers, and hyphens only. Maximum 64 characters. Should match your directory name.
  • description (required) — Tells Claude when to use the skill. Maximum 1,024 characters. This is the most important field because Claude uses it for matching.
  • allowed-tools (optional) — Pre-approves the listed tools, so Claude can use them without asking permission while the skill is active.
  • model (optional) — Specifies which Claude model to use for the skill.
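
To see the two required fields on their own, here is a minimal sketch of a frontmatter block. The skill name pr-summary, its directory, and the description text are hypothetical; the naming rules and length limits are the ones listed above.

```yaml
---
# Hypothetical skill, assumed to live at pr-summary/SKILL.md.
# Lowercase letters, numbers, and hyphens only; matches the directory name.
name: pr-summary
# Up to 1,024 characters; Claude matches requests against this text.
description: Summarizes the changes in a pull request. Use when the user asks for a PR summary or description.
---
```

With no model or allowed-tools field, this skill doesn't request a specific model and pre-approves nothing.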

Writing Effective Descriptions

Be explicit. If someone told you "your job is to help with docs," you wouldn't know what to do, and a description that vague leaves Claude guessing too.

A good description answers two questions:

  1. What does the skill do?
  2. When should Claude use it?

If your skill isn't triggering when you expect it to, try adding more keywords that match how you actually phrase your requests. The description is what Claude uses to decide whether a skill is relevant, so the language matters.
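
As a rough before-and-after, here is one way to turn "help with docs" into a description that answers both questions. The name docs-helper and all of the wording are hypothetical, so swap in the phrases you actually use.

```yaml
---
# Hypothetical skill name and description text.
name: docs-helper
# Too vague, since it names no concrete task and no trigger:
#   description: Helps with docs.
# Better: sentence one says what the skill does, sentence two says when to use it.
description: Writes and updates README files and API reference pages. Use when the user asks to document a function, update the README, or write docs for an endpoint.
---
```

The second sentence carries the keywords (document, README, docs, endpoint) that a real request is likely to contain.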

Pre-approving Tools with allowed-tools

Sometimes a skill relies on the same handful of tools every time it runs, and you don't want to approve each call by hand. The allowed-tools field pre-approves the tools you list, so Claude can use them without a permission prompt for the rest of the turn that invoked the skill. The grant clears when you send your next message.

In the example below, the allowed-tools field is set to Read, Grep, Glob, Bash. When this skill is active, Claude can use those four tools without asking permission. It doesn't lose access to anything else: if the skill's instructions lead Claude to edit or write a file, that call goes through your normal permission settings like any other.

One caution: listing Bash on its own pre-approves shell commands in general, so reserve that for skills you trust, or narrow it to a pattern such as Bash(git status *).

yaml
---
name: codebase-onboarding
description: Helps new developers understand how the system works.
allowed-tools: Read, Grep, Glob, Bash
model: sonnet
---
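
If blanket Bash access is more than the skill needs, a narrower version might look like this sketch. Bash(git status *) is the pattern mentioned above; Bash(git log *) is an assumed second pattern written in the same form.

```yaml
---
name: codebase-onboarding
description: Helps new developers understand how the system works.
# Read-only tools plus two shell patterns instead of all of Bash.
# Assumption: Bash(git log *) follows the same syntax as Bash(git status *).
allowed-tools: Read, Grep, Glob, Bash(git status *), Bash(git log *)
model: sonnet
---
```

Other shell commands are still available to Claude, but they go through your normal permission settings.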

If you omit allowed-tools entirely, nothing is pre-approved and Claude uses its normal permission model for every tool. To go the other way and take tools away while a skill is active, use a separate Claude Code frontmatter field, disallowed-tools, which removes the tools you list from the set Claude can use.
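
The two fields can be pictured side by side in a sketch of a review skill that shouldn't modify files. The name read-only-review and its description are hypothetical, and the sketch assumes disallowed-tools takes the same comma-separated list as allowed-tools and that the file-changing tools are named Edit and Write.

```yaml
---
# Hypothetical skill name and description text.
name: read-only-review
description: Reviews code and reports problems without changing files. Use when the user asks for a code review.
# Pre-approved: no permission prompt for these.
allowed-tools: Read, Grep, Glob
# Removed from the set Claude can use while the skill is active.
# Assumption: same list format as allowed-tools, and these tool names.
disallowed-tools: Edit, Write
---
```

Any tool in neither list, such as Bash, stays under the normal permission model. A shell command can also change files, so you may want to disallow Bash as well.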

Progressive Disclosure

Skills share Claude's context window with your conversation. When Claude activates a skill, it loads the contents of that skill's SKILL.md into context. But many skills also depend on references, examples, or utility scripts.

Cramming everything into one 2,000-line file has two problems: it takes up a lot of the context window, and it's hard to maintain.

Progressive disclosure solves this. Keep essential instructions in SKILL.md and put detailed reference material in separate files that Claude reads only when needed.

The open standard suggests organizing your skill directory with:

  • scripts/ — Executable code
  • references/ — Additional documentation
  • assets/ — Images, templates, or other data files

Then, in SKILL.md, link to the supporting files with clear instructions about when to load them.

For example, a skill can tell Claude to read architecture-guide.md only when someone asks about system design. If they're asking where to add a component, Claude never loads that file. It's like keeping a table of contents in the context window rather than the entire document.
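
A minimal sketch of such a SKILL.md might look like this. It assumes architecture-guide.md lives in references/; the second file, component-guide.md, and the instruction wording are hypothetical.

```markdown
---
# Assumption: both guides live in references/ next to this file.
# component-guide.md is a hypothetical file name.
name: codebase-onboarding
description: Helps new developers understand how the system works.
---

# Codebase onboarding

Answer from the code itself first. Read a reference file only when
the question matches its topic:

- System design questions: read
  [architecture-guide.md](references/architecture-guide.md)
- Where to add a component: read
  [component-guide.md](references/component-guide.md)
```

Each link is paired with a condition, which tells Claude when a file is worth loading and when it can be skipped.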

A good rule of thumb: keep SKILL.md under 500 lines. If you're exceeding that, consider whether the content should be split into separate reference files.

Using Scripts Efficiently

Scripts in your skill directory can run without loading their contents into context: the script executes, and only its output consumes tokens. In your SKILL.md, tell Claude to run the script, not read it.

This is particularly useful for:

  • Environment validation
  • Data transformations that need to be consistent
  • Operations that are more reliable as tested code than generated code
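
For the environment validation case, the instruction could be worded as in this sketch. The skill name env-check, the script scripts/validate_env.py, and its behavior (printing one line per problem) are all hypothetical.

```markdown
---
# Hypothetical skill; assumes scripts/validate_env.py exists
# and prints one line per problem it finds.
name: env-check
description: Checks that the local development environment is set up correctly. Use when the user reports setup or build problems.
---

# Environment check

1. From this skill's directory, run `python3 scripts/validate_env.py`.
   Do not open or read the script.
2. Summarize the output and suggest a fix for each problem it reports.
```

However long the script is, only the lines it prints end up in context, so it pays to keep its output short.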

Lesson reflection

  • Think about a skill you'd like to build that involves multiple files. How would you structure the SKILL.md versus supporting reference files?
  • For a skill your team shares, which tools would you pre-approve with allowed-tools, and which would you rather Claude keep asking about?

What's next

In the next lesson, we'll compare skills to the other ways you can customize Claude Code (CLAUDE.md, subagents, hooks, and MCP servers) so you can choose the right tool for each situation.