In this lesson
By the end, you’ll be able to:
  • Share skills with your team by committing them to a Git repository
  • Distribute skills across projects through plugins and marketplaces
  • Deploy skills organization-wide using enterprise managed settings
  • Configure custom subagents to use specific skills

Sharing skills

Sharing skills · 4 min

Skills become much more valuable when they're shared across a team or organization. This video covers the three main distribution methods (repository commits, plugins, and enterprise managed settings) and explains how to configure custom subagents to use skills. You'll learn which approach fits which scenario and how to handle an important gotcha: subagents don't automatically inherit the skills you've already invoked.

Key takeaways

  • Project skills committed in .claude/skills are shared through Git, so anyone who clones the repo gets them
  • Plugins let you distribute skills across repositories via marketplaces for broader community use
  • Enterprise managed settings deploy skills organization-wide with the highest priority, ideal for mandatory standards and compliance
  • Subagents don't see the skills you've already invoked. If they have the Skill tool, they can still find and invoke skills
  • Built-in agents (like Explore and Plan) don't preload skills. Only custom subagents can list skills to load at startup, in their skills field

A PR review skill that only you use is helpful, but the same skill shared with your entire team standardizes code review, because everyone's pull requests are checked against the same criteria. Let's look at the different ways you can distribute skills.

Committing Skills to Your Repository

The simplest way to share skills is to commit them directly to your repository. Place them in .claude/skills, and anyone who clones the repo gets them with no extra installation.

When you push updates, everyone gets them on the next pull. This approach works well for:

  • Team coding standards
  • Project-specific workflows
  • Skills that reference your codebase structure

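The .claude directory holds your agents, hooks, skills, and project settings. Once committed, they're version-controlled and shared with the team through normal Git workflows. The exception is .claude/settings.local.json, which holds personal overrides and is meant to stay out of version control.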
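
To make the layout concrete, here's a minimal sketch that creates a project skill in the folder you would commit. The add_project_skill helper, the pr-review skill, and its text are hypothetical, and the sketch assumes SKILL.md starts with name and description frontmatter fields. It writes to a temporary folder that stands in for your repository.

```python
import tempfile
from pathlib import Path


def add_project_skill(repo: Path, name: str, description: str, body: str) -> Path:
    """Hypothetical helper: write .claude/skills/<name>/SKILL.md and return its path."""
    skill_dir = repo / ".claude" / "skills" / name
    skill_dir.mkdir(parents=True, exist_ok=True)
    skill_file = skill_dir / "SKILL.md"
    # Assumption: the frontmatter carries name and description fields.
    skill_file.write_text(
        f"---\nname: {name}\ndescription: {description}\n---\n\n{body}\n",
        encoding="utf-8",
    )
    return skill_file


repo = Path(tempfile.mkdtemp())  # stand-in for your repository root
path = add_project_skill(
    repo,
    "pr-review",  # hypothetical skill name
    "Reviews pull requests against team standards.",
    "Check tests, naming, and error handling.",
)
print(path.relative_to(repo).as_posix())  # .claude/skills/pr-review/SKILL.md
```

In a real repository, you would then run git add .claude/skills, commit, and push like any other change.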

Distributing Skills Through Plugins

Plugins extend Claude Code with custom functionality that's packaged for sharing across teams and projects. In your plugin project, create a skills directory that follows the same structure as .claude/skills: each skill gets its own folder with a SKILL.md file inside.
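
The sketch below shows one way that layout could look. The scaffold_plugin helper, the frontend-tools plugin name, and the skill descriptions are hypothetical. It also assumes a manifest at .claude-plugin/plugin.json containing a name field; check the plugin documentation for the fields your version expects.

```python
import json
import tempfile
from pathlib import Path


def scaffold_plugin(root: Path, plugin_name: str, skills: dict) -> list:
    """Hypothetical helper: create a plugin skeleton and list the files under root."""
    # Assumption: the manifest lives at .claude-plugin/plugin.json.
    manifest_dir = root / ".claude-plugin"
    manifest_dir.mkdir(parents=True, exist_ok=True)
    (manifest_dir / "plugin.json").write_text(
        json.dumps({"name": plugin_name}, indent=2), encoding="utf-8"
    )

    # Each skill gets its own folder with a SKILL.md file inside.
    for name, description in skills.items():
        skill_dir = root / "skills" / name
        skill_dir.mkdir(parents=True, exist_ok=True)
        (skill_dir / "SKILL.md").write_text(
            f"---\nname: {name}\ndescription: {description}\n---\n",
            encoding="utf-8",
        )

    return sorted(p.relative_to(root).as_posix() for p in root.rglob("*") if p.is_file())


files = scaffold_plugin(
    Path(tempfile.mkdtemp()),
    "frontend-tools",  # hypothetical plugin name
    {
        "accessibility-audit": "Audits markup for accessibility issues.",
        "performance-check": "Flags common frontend performance problems.",
    },
)
for f in files:
    print(f)
# .claude-plugin/plugin.json
# skills/accessibility-audit/SKILL.md
# skills/performance-check/SKILL.md
```

In this layout, the skills directory sits at the plugin root rather than inside a .claude folder.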

After you publish your plugin to a marketplace, other users can discover it and install it in Claude Code.

[Screenshot: the Claude Code Discover plugins view, a searchable list of plugins from claude-plugins-official with install counts.]

This approach works best when your skills don't depend on one project's structure and would be useful to people beyond your immediate team.

Enterprise Deployment Through Managed Settings

Administrators can deploy skills organization-wide through managed settings. Each skill goes in .claude/skills/ inside the managed settings directory on each machine, for example, /etc/claude-code/.claude/skills/ on Linux. Enterprise skills take the highest priority: they override personal and project skills with the same name.
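
The override rule can be pictured as "the first level to define a name wins." This is a simplified model, not Claude Code's actual loader. The resolve_skills helper and the skill names are hypothetical, and ranking personal above project is an assumption; only enterprise coming first is established here.

```python
# Highest priority first. Assumption: personal ranks above project.
PRIORITY = ["enterprise", "personal", "project"]


def resolve_skills(skills_by_level: dict) -> dict:
    """Hypothetical helper: map each skill name to the level whose copy is used."""
    winners = {}
    for level in PRIORITY:
        for name in skills_by_level.get(level, set()):
            # setdefault keeps the first (highest-priority) level seen for a name.
            winners.setdefault(name, level)
    return winners


# Hypothetical skill names; security-review is defined at all three levels.
winners = resolve_skills({
    "enterprise": {"security-review"},
    "personal": {"security-review", "pr-review"},
    "project": {"security-review", "db-migrations"},
})
print(winners["security-review"])  # enterprise
print(winners["db-migrations"])    # project
```

Only name collisions are affected: skills with unique names at lower levels remain available.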

[Screenshot: managed-settings.json with telemetry environment variables, two company announcements, and a strictKnownMarketplaces list.]

Managed settings also control plugins. For example, strictKnownMarketplaces limits which marketplaces people can add and install plugins from. The screenshot above includes an npm entry, which matches nothing, so this example uses a url entry instead:

json
{
  "strictKnownMarketplaces": [
    {
      "source": "github",
      "repo": "acme-corp/approved-plugins"
    },
    {
      "source": "url",
      "url": "https://plugins.example.com/marketplace.json"
    }
  ]
}
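
You can think of this setting as an allowlist. The sketch below models that idea with the two entries above. The is_allowed helper and the someone/other-plugins repo are hypothetical. Leaving the setting out means users can add any marketplace. The helper only checks whether a source equals one of the entries. The real matching rules are more detailed: for example, a github entry whose repo is acme-corp/* matches every repository under that owner.

```python
import json

MANAGED_SETTINGS = json.loads("""
{
  "strictKnownMarketplaces": [
    {"source": "github", "repo": "acme-corp/approved-plugins"},
    {"source": "url", "url": "https://plugins.example.com/marketplace.json"}
  ]
}
""")


def is_allowed(marketplace: dict, settings: dict) -> bool:
    """Hypothetical helper: check a marketplace source against the allowlist."""
    allowlist = settings.get("strictKnownMarketplaces")
    if allowlist is None:
        return True  # Unset: users can add any marketplace.
    # This helper compares entries exactly and doesn't handle owner wildcards.
    return marketplace in allowlist


approved = {"source": "github", "repo": "acme-corp/approved-plugins"}
unlisted = {"source": "github", "repo": "someone/other-plugins"}  # hypothetical repo
print(is_allowed(approved, MANAGED_SETTINGS))  # True
print(is_allowed(unlisted, MANAGED_SETTINGS))  # False
```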

Enterprise deployment is the right choice for mandatory standards, security requirements, compliance workflows, and coding practices that must be consistent across the organization. The key word here is "must."

Skills and Subagents

Here's something that surprises people: a subagent doesn't see the skills you've already invoked. When you delegate a task to a subagent, it starts with a fresh context. (A fork is the exception: it starts with a copy of your conversation.) A subagent that starts fresh can still find and invoke skills, as long as it has the Skill tool.

There are important distinctions to understand:

  • Built-in agents (like Explore and Plan) don't preload skills
  • Custom subagents you define can preload the skills you list in their skills field. If you give one a tools list, keep Skill in it so the subagent can still invoke unlisted skills
  • Preloaded skills are loaded in full when the subagent starts, not on demand as they are in the main conversation
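
The rules above can be sketched as a small model of which skills a custom subagent preloads and which it can still reach later. This is an illustration, not Claude Code's implementation. The skill_access helper and the pr-review skill are hypothetical, and it assumes that a subagent with no tools list keeps the Skill tool.

```python
from typing import Optional


def skill_access(tools: Optional[list], listed: list, available: set) -> tuple:
    """Hypothetical helper: return (preloaded, on_demand) sets of skill names."""
    # Skills named in the skills field are loaded at startup, if they exist.
    preloaded = set(listed) & available
    # Assumption: omitting the tools list leaves the Skill tool in place.
    has_skill_tool = tools is None or "Skill" in tools
    on_demand = available - preloaded if has_skill_tool else set()
    return preloaded, on_demand


available = {"accessibility-audit", "performance-check", "pr-review"}
listed = ["accessibility-audit", "performance-check"]

with_skill = skill_access(["Read", "Grep", "Skill"], listed, available)
without_skill = skill_access(["Read", "Grep"], listed, available)
print(sorted(with_skill[1]))     # ['pr-review']
print(sorted(without_skill[1]))  # []
```

Both subagents preload the same two skills, but dropping Skill from the tools list cuts off access to anything unlisted.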

To create a custom subagent with skills, add an agent markdown file in .claude/agents. You can write the file yourself or ask Claude to create it for you. If .claude/agents didn't exist when your session started, restart Claude Code to load the new subagent. The screenshot below shows the /agents wizard, which was removed in Claude Code v2.1.198.

[Screenshot: the Claude Code new agent prompt, with typed text starting "I want you to review the frontend for any issues with accessibility".]

The agent file's skills field lists which skills to load. Here's what the frontmatter looks like:

yaml
---
name: frontend-security-accessibility-reviewer
description: "Use this agent when you need to review frontend code for accessibility..."
tools: Bash, Glob, Grep, Read, WebFetch, WebSearch, Skill
model: sonnet
color: blue
skills: accessibility-audit, performance-check
---

When you delegate to this subagent, it starts with both skills loaded and applies them to every review. To set this up, first make sure the skills exist in your .claude/skills directory, then either create a new subagent or add the skills field to an existing agent's markdown file.
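
A typo in the skills field is easy to miss, so a quick check can help. This minimal sketch compares an agent's skills field against the folders in .claude/skills. Both helpers are hypothetical. It assumes the comma-separated, single-line form shown in the frontmatter above and looks only at project skills, so personal, plugin, or enterprise skills would be reported as missing.

```python
import tempfile
from pathlib import Path


def listed_skills(agent_text: str) -> list:
    """Hypothetical helper: read a one-line, comma-separated skills field."""
    lines = agent_text.splitlines()
    end = lines.index("---", 1)  # closing delimiter of the frontmatter
    for line in lines[1:end]:
        key, _, value = line.partition(":")
        if key.strip() == "skills":
            return [s.strip() for s in value.split(",") if s.strip()]
    return []


def missing_skills(project: Path, agent_text: str) -> list:
    """Hypothetical helper: return listed skills with no project SKILL.md."""
    skills_dir = project / ".claude" / "skills"
    return [
        name
        for name in listed_skills(agent_text)
        if not (skills_dir / name / "SKILL.md").is_file()
    ]


agent_text = """---
name: frontend-security-accessibility-reviewer
skills: accessibility-audit, performance-check
---
"""

# Build a throwaway project that contains only one of the two skills.
project = Path(tempfile.mkdtemp())
skill_dir = project / ".claude" / "skills" / "accessibility-audit"
skill_dir.mkdir(parents=True)
(skill_dir / "SKILL.md").touch()

print(missing_skills(project, agent_text))  # ['performance-check']
```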

This pattern works well when:

  • You want isolated task delegation with specific expertise
  • Different subagents need different skills (frontend reviewer vs. backend reviewer)
  • You want to enforce standards in delegated work without relying on prompts

Lesson reflection

  • Which sharing method (repository, plugin, enterprise) makes the most sense for the skills you've been thinking about building?
  • Do you have workflows where custom subagents with specific skills would improve consistency in delegated work?

What's next

In the final lesson, you'll learn how to troubleshoot common skill issues, including skills that don't trigger, priority conflicts, and runtime errors, with a practical checklist you can reference anytime.