Skills vs. other Claude Code features

Lesson 4 · 6 min

In this lesson

By the end, you’ll be able to:
  • Compare skills to CLAUDE.md, subagents, hooks, and MCP servers
  • Choose the right Claude Code customization feature for a given use case
  • Design a complementary setup that combines multiple features effectively

Skills vs. other Claude Code features · 3 min

Summary

Claude Code offers several customization options, and choosing the wrong one can lead to unnecessary complexity. This video breaks down when to use skills versus CLAUDE.md, subagents, hooks, and MCP servers. You'll learn the key differences between each option and how they complement each other in a typical development setup.

Key takeaways

  • CLAUDE.md loads into every conversation and is best for always-on project standards. Skills load on demand and are best for task-specific expertise.
  • Subagents run in isolated execution contexts, so use them for delegated work. Skills add knowledge to your current conversation.
  • Hooks are event-driven: they fire on events such as file saves and tool calls. Skills are request-driven: they activate based on what you're asking.
  • MCP servers provide external tools and integrations, which puts them in a different category from skills.
  • Each feature has its own specialty. Combine them rather than forcing everything into one approach.

Claude Code offers several customization options: skills, CLAUDE.md, subagents, hooks, and MCP servers. They solve different problems, and knowing when to use each one keeps you from building the wrong thing. Let's break them down.

CLAUDE.md vs Skills

CLAUDE.md loads into every conversation, regardless of what you ask. If you want Claude to use TypeScript strict mode throughout your project, put that instruction in your CLAUDE.md file.

Skills load on demand. When Claude matches a request to a skill, that skill's instructions join the conversation. Your PR review checklist doesn't need to be in context while you're writing new code; packaged as a skill, it activates only when you ask for a review.
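
The difference in loading can be sketched as a toy model. The Skill class, its triggers field, and build_context are hypothetical names, and keyword overlap is a simplification swapped in for however Claude actually matches a request to a skill.

```python
import re
from dataclasses import dataclass


@dataclass(frozen=True)
class Skill:
    """Hypothetical stand-in for a skill definition."""
    name: str
    triggers: frozenset  # Assumption: keywords replace Claude's own matching.
    instructions: str


def build_context(claude_md: str, skills: list, request: str) -> list:
    """Return the instructions in context for one request."""
    words = set(re.findall(r"[a-z]+", request.lower()))
    context = [claude_md]  # CLAUDE.md is included unconditionally.
    for skill in skills:
        if skill.triggers & words:  # A skill joins only when it matches.
            context.append(skill.instructions)
    return context


CLAUDE_MD = "Use TypeScript strict mode."
SKILLS = [Skill("pr-review", frozenset({"review"}), "Follow the PR review checklist.")]

print(build_context(CLAUDE_MD, SKILLS, "Write a new login form"))
# ['Use TypeScript strict mode.']
print(build_context(CLAUDE_MD, SKILLS, "Review my pull request"))
# ['Use TypeScript strict mode.', 'Follow the PR review checklist.']
```

Anything in CLAUDE.md occupies context on both requests, while the checklist appears only on the second.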

Use CLAUDE.md for:

  • Project-wide standards that always apply
  • Constraints like "never modify the database schema"
  • Framework preferences and coding style

Use Skills for:

  • Task-specific expertise
  • Knowledge that's only relevant sometimes
  • Detailed procedures that would clutter every conversation
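
On disk, the split might look like the sketch below, which writes the always-on rules and the occasional checklist to separate files. It assumes project skills live at .claude/skills/<name>/SKILL.md with name and description frontmatter; the pr-review name, the checklist items, and the scaffold helper are hypothetical.

```python
import tempfile
from pathlib import Path

# Always-on standards and constraints.
CLAUDE_MD = """\
# Project standards
- Use TypeScript strict mode.
- Never modify the database schema.
"""

# On-demand procedure. Assumption: frontmatter uses name and description.
# The skill name and checklist items are hypothetical.
SKILL_MD = """\
---
name: pr-review
description: Checklist for reviewing pull requests. Use when asked to review a PR.
---
1. Confirm that new behavior has tests.
2. Flag any change to a public interface.
"""


def scaffold(root: Path) -> list:
    """Write both files under root and return their relative paths."""
    files = {
        "CLAUDE.md": CLAUDE_MD,
        ".claude/skills/pr-review/SKILL.md": SKILL_MD,  # Assumed location.
    }
    for relative, text in files.items():
        path = root / relative
        path.parent.mkdir(parents=True, exist_ok=True)
        path.write_text(text, encoding="utf-8")
    return list(files)


# Write into a throwaway directory so no real project is touched.
with tempfile.TemporaryDirectory() as tmp:
    print(scaffold(Path(tmp)))
```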

Skills vs Subagents

Skills add knowledge to your current conversation. When a skill activates, its instructions join the existing context.

Subagents run in a separate context. They receive a task, work on it independently, and return results. They're isolated from the main conversation.
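
A minimal sketch of that isolation, treating a context as a plain list of messages. All function names and messages here are hypothetical; the point is only what ends up in the main conversation.

```python
from typing import Callable


def activate_skill(conversation: list, instructions: str) -> None:
    """A skill's instructions join the existing context."""
    conversation.append(instructions)


def delegate(conversation: list, task: str, work: Callable[[list], str]) -> None:
    """A subagent starts from a fresh context and hands back only its result."""
    scratch = [task]  # Holds the task, but none of the main conversation.
    conversation.append(work(scratch))


def search_files(scratch: list) -> str:
    """Hypothetical subagent job whose intermediate steps stay in scratch."""
    scratch.extend(["read a.py", "read b.py"])
    return f"Checked {len(scratch) - 1} files"  # Exclude the task entry.


conversation = ["user: review my change"]
activate_skill(conversation, "skill: follow the review checklist")
delegate(conversation, "find related files", search_files)
print(conversation)
# ['user: review my change', 'skill: follow the review checklist', 'Checked 2 files']
```

The intermediate reads never reach the main list, while the skill's instructions stay in it for the rest of the conversation.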

Use Subagents when:

  • You want to delegate a task to a separate execution context
  • The task needs different tool access from the main conversation
  • You want to keep delegated work isolated from your main context

Use Skills when:

  • You want to enhance Claude's knowledge for the current task
  • The expertise applies throughout a conversation
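
To illustrate different tool access, the sketch below renders a definition for a read-only subagent. It assumes subagents are Markdown files under .claude/agents/ with name, description, and tools frontmatter; the code-searcher agent and the render_subagent helper are hypothetical.

```python
def render_subagent(name: str, description: str, tools: list, prompt: str) -> str:
    """Build the text of a subagent definition (hypothetical helper).

    Assumption: frontmatter fields are name, description, and a
    comma-separated tools list, followed by the system prompt.
    """
    return "\n".join([
        "---",
        f"name: {name}",
        f"description: {description}",
        f"tools: {', '.join(tools)}",
        "---",
        prompt,
        "",
    ])


# No editing or shell tools are listed, so this agent is limited to reading.
definition = render_subagent(
    name="code-searcher",  # Hypothetical agent name.
    description="Finds where a symbol is used and reports a short summary.",
    tools=["Read", "Grep", "Glob"],
    prompt="Search the repository and return file paths with one-line notes.",
)
print(definition)  # Assumed destination: .claude/agents/code-searcher.md
```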

Skills vs Hooks

Hooks are event-driven: they fire whenever their event occurs, no matter what you asked for. A hook might run a linter every time Claude saves a file, or validate input before certain tool calls.

Skills are request-driven. They activate based on what you're asking.
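
As a sketch of validation before a tool call, the script below rejects edits to a schema file. It assumes a pre-tool-call hook receives JSON on stdin containing tool_input.file_path, and that exit code 2 blocks the call; the db/schema.sql path and the --hook flag are hypothetical.

```python
import io
import json
import sys

PROTECTED = "db/schema.sql"  # Hypothetical path to the schema file.


def check(stream) -> int:
    """Return an exit code for one tool call described as JSON on stream."""
    event = json.load(stream)
    # Assumption: file-editing tools report their target as tool_input.file_path.
    file_path = event.get("tool_input", {}).get("file_path", "")
    if file_path.endswith(PROTECTED):
        print(f"Edits to {PROTECTED} are not allowed.", file=sys.stderr)
        return 2  # Assumption: exit code 2 blocks the tool call.
    return 0


if "--hook" in sys.argv:  # Hypothetical flag for running as an installed hook.
    sys.exit(check(sys.stdin))

# Demo with a simulated event instead of real stdin.
sample = json.dumps({"tool_input": {"file_path": "/repo/db/schema.sql"}})
print(check(io.StringIO(sample)))  # 2
```

The check looks only at the event, never at the wording of the request. It also inspects only the file_path field, so a shell command that rewrites the file would need its own check.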

Use Hooks for:

  • Operations that should run on every file save
  • Validation before specific tool calls
  • Automated side effects of Claude's actions

Use Skills for:

  • Knowledge that informs how Claude handles requests
  • Guidelines that affect Claude's reasoning
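
The lint-on-save case might be registered roughly as follows. This sketch assumes hooks are configured in .claude/settings.json, that a file save corresponds to a PostToolUse event matching the Edit or Write tools, and that the project has an npm run lint script; the command_hook helper is hypothetical.

```python
import json


def command_hook(matcher: str, command: str) -> dict:
    """Pair a tool-name matcher with a shell command (hypothetical helper)."""
    return {"matcher": matcher, "hooks": [{"type": "command", "command": command}]}


# Assumption: this nesting matches the hooks section of .claude/settings.json.
settings = {
    "hooks": {
        # Run the linter after Claude edits or writes a file.
        # Assumption: the project defines an npm "lint" script.
        "PostToolUse": [command_hook("Edit|Write", "npm run lint")],
    }
}

settings_json = json.dumps(settings, indent=2)
print(settings_json)
```

Nothing in this configuration teaches Claude how to write lint-clean code; that kind of guidance would belong in a skill or in CLAUDE.md.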

Putting It All Together

A typical setup might include:

  • CLAUDE.md — always-on project standards
  • Skills — task-specific expertise that loads on demand
  • Hooks — automated operations triggered by events
  • Subagents — isolated execution contexts for delegated work
  • MCP servers — external tools and integrations

Each feature has its own specialty, and you can use several at once, so don't force everything into skills when another option fits better. Reach for skills when you need task-specific expertise, CLAUDE.md for always-on instructions, subagents for isolated work, hooks for reacting to events, and MCP for external tools.
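
Because the features coexist, a single repository can hold all five. The sketch below reports which ones a project has configured. The file locations (CLAUDE.md, .claude/skills, .claude/agents, .claude/settings.json, .mcp.json) and JSON keys are assumptions about project-level setup, and the function and server names are hypothetical.

```python
import json
import tempfile
from pathlib import Path


def read_json(path: Path) -> dict:
    """Return parsed JSON, or an empty dict when the file is missing."""
    return json.loads(path.read_text(encoding="utf-8")) if path.is_file() else {}


def detect_features(root: Path) -> dict:
    """Report which features appear configured. All paths are assumptions."""
    claude_dir = root / ".claude"
    return {
        "CLAUDE.md": (root / "CLAUDE.md").is_file(),
        "skills": any(claude_dir.glob("skills/*/SKILL.md")),
        "hooks": bool(read_json(claude_dir / "settings.json").get("hooks")),
        "subagents": any(claude_dir.glob("agents/*.md")),
        "MCP servers": bool(read_json(root / ".mcp.json").get("mcpServers")),
    }


# Demo project with only CLAUDE.md and one hypothetical MCP server.
with tempfile.TemporaryDirectory() as tmp:
    project = Path(tmp)
    (project / "CLAUDE.md").write_text("Use strict mode.\n", encoding="utf-8")
    servers = {"mcpServers": {"example": {"command": "example-server"}}}
    (project / ".mcp.json").write_text(json.dumps(servers), encoding="utf-8")
    report = detect_features(project)

print([name for name, present in report.items() if present])
# ['CLAUDE.md', 'MCP servers']
```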

Use skills for knowledge that Claude should apply automatically whenever the topic comes up, and combine them with the other features to cover needs that skills don't.
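
One way to condense the comparisons into a checklist is a short decision function. The choose_feature name, its parameters, and the order of the questions are assumptions for illustration, not an official rule.

```python
def choose_feature(
    *,
    needs_external_tool: bool = False,
    triggered_by_event: bool = False,
    needs_isolation: bool = False,
    always_applies: bool = False,
) -> str:
    """Suggest a feature for one need (hypothetical helper).

    Assumption: the first matching question wins, in the order below.
    """
    if needs_external_tool:
        return "MCP server"
    if triggered_by_event:
        return "hook"
    if needs_isolation:
        return "subagent"
    if always_applies:
        return "CLAUDE.md"
    return "skill"  # What remains is knowledge that is relevant only sometimes.


print(choose_feature(always_applies=True))      # CLAUDE.md
print(choose_feature(triggered_by_event=True))  # hook
print(choose_feature())                         # skill
```

A need that answers yes to more than one question is often two needs in disguise, and each part can go to its own feature.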

Lesson reflection

  • Look at your current CLAUDE.md file. Is there anything in it that would work better as a skill (loaded only when relevant)?
  • Think about your team's development workflow. Which combination of Claude Code features (skills, hooks, subagents, MCP) would address your most common pain points?

What's next

In the next lesson, you'll learn how to share skills with your team and organization — from committing them to repositories, to distributing via plugins, to enterprise-wide deployment through managed settings.