In this lesson

By the end, you’ll be able to:
  • Define what Claude Code skills are and how they work
  • Explain where skills live (personal vs. project directories)
  • Distinguish between skills, CLAUDE.md, and slash commands
  • Identify scenarios where skills are the right customization tool

What are skills?

What are skills? · 3 min

This video introduces skills: reusable markdown instructions that teach Claude Code how to handle specific tasks automatically. Instead of repeating instructions every time you ask Claude to review a PR or write a commit message, you write a skill once and Claude applies it whenever the task comes up. The video covers what skills are, where they live, and how they compare to other Claude Code customization options.

Key takeaways

  • Skills are folders of instructions that Claude Code can discover and use to handle tasks more accurately. Each skill folder contains a SKILL.md file with a name and description in its frontmatter
  • Claude uses the description to match skills to requests. When you ask Claude to do something, it compares your request against available skill descriptions and activates the ones that match
  • Personal skills go in ~/.claude/skills and follow you across all projects. Project skills go in .claude/skills inside a repository and are shared with anyone who clones it
  • Skills load on demand. Unlike CLAUDE.md (which loads into every conversation) or slash commands (which require explicit invocation), skills activate automatically when Claude recognizes the situation
  • If you find yourself explaining the same thing to Claude repeatedly, that's a skill waiting to be written

Every time you explain your team's coding standards to Claude, you're repeating yourself. For every PR review, you re-describe how you want feedback structured. For every commit message, you remind Claude of your preferred format. Skills fix this.

At its core, a skill is a markdown file that you write once to teach Claude how to do something. Claude then applies that knowledge automatically whenever it's relevant.

What Skills Are

Skills are folders of instructions and resources that Claude Code can discover and use to handle tasks more accurately. Each skill folder contains a SKILL.md file whose frontmatter (the YAML block between the --- lines at the top of the file) gives the skill a name and a description.

The description is how Claude decides whether to use the skill. Claude reads your request, compares it to all available skill descriptions, and activates the ones that match. When you ask Claude to review a PR, for example, a skill whose description mentions reviewing pull requests is the one that loads.
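
To build intuition for why the description matters, here is a toy sketch of the matching step. It swaps in simple keyword overlap, which is an assumption for illustration only: Claude itself judges relevance from the meaning of the text, not from shared words. The commit-message skill, the stop-word list, and both function names are hypothetical.

```python
import re

# The pr-review description is the one used in this lesson;
# commit-message is a hypothetical second skill.
SKILLS = {
    "pr-review": "Reviews pull requests for code quality. "
                 "Use when reviewing PRs or checking code changes.",
    "commit-message": "Writes commit messages in the team format. "
                      "Use when committing.",
}

# Assumption: a tiny list of filler words to ignore when comparing.
STOP_WORDS = {"a", "for", "in", "my", "or", "the", "this", "use", "when"}


def keywords(text: str) -> set[str]:
    """Hypothetical helper: lowercase words in text, minus filler words."""
    return set(re.findall(r"[a-z]+", text.lower())) - STOP_WORDS


def match_skills(request: str, skills: dict[str, str]) -> list[str]:
    """Hypothetical stand-in for matching: keep skills sharing a keyword."""
    wanted = keywords(request)
    return [name for name, desc in skills.items() if wanted & keywords(desc)]


print(match_skills("Check the code quality of this pull request", SKILLS))  # ['pr-review']
print(match_skills("Explain this stack trace", SKILLS))  # []
```

Even in this simplified form, only the description takes part in the decision, so a description that never says when to use the skill gives Claude little to match against.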

Here's what a skill's frontmatter looks like:

yaml
---
name: pr-review
description: Reviews pull requests for code quality. Use when reviewing PRs or checking code changes.
---

Below the frontmatter, you write the actual instructions: your review checklist, formatting preferences, or whatever else Claude needs to know for that task.
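
A minimal sketch of a complete SKILL.md, split into its two parts. The frontmatter is the pr-review example above; the three checklist items and the split_skill helper are hypothetical, and the helper assumes flat "key: value" lines rather than full YAML.

```python
# Frontmatter from the lesson; the checklist body is a hypothetical example.
SKILL_MD = """\
---
name: pr-review
description: Reviews pull requests for code quality. Use when reviewing PRs or checking code changes.
---
1. Summarize what the change does.
2. Flag bugs and missing tests before style issues.
3. Suggest a concrete fix for each finding.
"""


def split_skill(text: str) -> tuple[dict[str, str], str]:
    """Hypothetical helper: return (frontmatter fields, instruction body)."""
    # Splitting on the first two '---' lines gives: '', frontmatter, body.
    _, header, body = text.split("---\n", 2)
    meta = {}
    for line in header.splitlines():
        # Assumption: every frontmatter line is a flat "key: value" pair.
        key, value = line.split(":", 1)
        meta[key.strip()] = value.strip()
    return meta, body.strip()


meta, body = split_skill(SKILL_MD)
print(meta["name"])          # pr-review
print(body.splitlines()[0])  # 1. Summarize what the change does.
```

The frontmatter tells Claude when the skill applies; the body tells Claude what to do once it does.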

Where Skills Live

You can store skills in different places depending on who needs them:

  • Personal skills go in ~/.claude/skills, under your home directory. These follow you across all your projects, so use them for personal preferences: your commit message style, your documentation format, how you like code explained.
  • Project skills go in .claude/skills inside the root directory of your repository. Anyone who clones the repo gets these skills automatically. This is where team standards live, like your company's brand guidelines or the fonts and colors it prefers for web design.

On Windows, personal skills live in C:/Users/<your-user>/.claude/skills.
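
The locations differ only in their root directory. This sketch spells out the resulting paths, assuming each skill sits in a subfolder named after it. The user name alice, the repository my-repo, and the skill_file helper are hypothetical placeholders.

```python
from pathlib import PurePath, PurePosixPath, PureWindowsPath


def skill_file(root: PurePath, name: str) -> PurePath:
    """Hypothetical helper: path to a skill's SKILL.md under a given root."""
    # Assumption: the skill's folder is named after the skill.
    return root / ".claude" / "skills" / name / "SKILL.md"


# "alice" and "my-repo" are hypothetical placeholders.
personal = skill_file(PurePosixPath("/home/alice"), "pr-review")
windows = skill_file(PureWindowsPath("C:/Users/alice"), "pr-review")
project = skill_file(PurePosixPath("/home/alice/my-repo"), "pr-review")

print(personal)            # /home/alice/.claude/skills/pr-review/SKILL.md
print(windows.as_posix())  # C:/Users/alice/.claude/skills/pr-review/SKILL.md
print(project)             # /home/alice/my-repo/.claude/skills/pr-review/SKILL.md
```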

Commit project skills to version control alongside your code so the whole team shares them.
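
A small simulation of who ends up with which skills. It is a sketch, not how Claude Code scans for skills: temporary folders stand in for home directories, a directory copy stands in for cloning a repository whose skills are committed, and the skill names and helper functions are hypothetical.

```python
import shutil
import tempfile
from pathlib import Path


def add_skill(root: Path, name: str) -> None:
    """Hypothetical helper: create .claude/skills/<name>/SKILL.md under root."""
    folder = root / ".claude" / "skills" / name
    folder.mkdir(parents=True)
    (folder / "SKILL.md").write_text(
        f"---\nname: {name}\ndescription: Placeholder.\n---\n"
    )


def list_skills(root: Path) -> list[str]:
    """Hypothetical helper: names of skill folders that contain a SKILL.md."""
    skills_dir = root / ".claude" / "skills"
    if not skills_dir.is_dir():
        return []
    return sorted(p.parent.name for p in skills_dir.glob("*/SKILL.md"))


with tempfile.TemporaryDirectory() as tmp:
    base = Path(tmp)
    add_skill(base / "my-home", "commit-message")  # personal skill
    add_skill(base / "repo", "pr-review")          # project skill

    # Assumption: copying the directory stands in for cloning the repo.
    shutil.copytree(base / "repo", base / "clone")

    mine = list_skills(base / "my-home") + list_skills(base / "repo")
    teammate = list_skills(base / "teammate-home") + list_skills(base / "clone")

print(mine)      # ['commit-message', 'pr-review']
print(teammate)  # ['pr-review']
```

The teammate receives the project skill with the repository, while the personal skill stays in your home directory.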

Skills vs. CLAUDE.md vs. Slash Commands

Claude Code has several ways to customize behavior. Skills are unique because they're automatic and task-specific. Here's how they compare:

  • CLAUDE.md files load into every conversation. If you want Claude to always use TypeScript's strict mode, that goes in CLAUDE.md.
  • Skills load on demand when they match your request. Initially, Claude loads only each skill's name and description, so skills take up little of your context window. Your PR review checklist doesn't need to be in context when you're debugging; it loads when you actually ask for a review.
  • Slash commands run only when you explicitly type them. Skills don't need that: Claude applies them when it recognizes the situation.
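
The three loading rules above can be modeled in a few lines. This is a simplified sketch of the idea, not Claude Code's actual implementation; the Skill class, build_context, the /deploy command, and all instruction text are hypothetical.

```python
from dataclasses import dataclass


@dataclass
class Skill:
    """Hypothetical model of a skill: frontmatter fields plus body."""
    name: str
    description: str
    instructions: str


def build_context(claude_md, skills, matched, commands, typed=None):
    """Hypothetical model of what enters the context for one request."""
    context = [claude_md]  # CLAUDE.md: always present
    # Skills: name and description are always present...
    context += [f"{s.name}: {s.description}" for s in skills]
    # ...but the full instructions load only for skills that matched.
    context += [s.instructions for s in skills if s.name in matched]
    # Slash commands: included only when explicitly typed.
    if typed in commands:
        context.append(commands[typed])
    return context


# All of the text below is hypothetical sample content.
CLAUDE_MD = "Always use TypeScript strict mode."
SKILLS = [Skill("pr-review", "Reviews pull requests.", "Full review checklist.")]
COMMANDS = {"/deploy": "Deployment steps."}

debugging = build_context(CLAUDE_MD, SKILLS, set(), COMMANDS)
reviewing = build_context(CLAUDE_MD, SKILLS, {"pr-review"}, COMMANDS)
deploying = build_context(CLAUDE_MD, SKILLS, set(), COMMANDS, typed="/deploy")

print("Full review checklist." in debugging)  # False
print("Full review checklist." in reviewing)  # True
print("Deployment steps." in deploying)       # True
```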

When Claude matches a skill to your request, you'll see it load in the terminal.

When to Use Skills

Skills work best for specialized knowledge that applies to specific tasks:

  • Code review standards your team follows
  • Commit message formats you prefer
  • Brand guidelines for your organization
  • Documentation templates for specific types of docs
  • Debugging checklists for particular frameworks

The rule of thumb is simple: if you find yourself explaining the same thing to Claude repeatedly, that's a skill waiting to be written.
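
As a rough illustration, suppose you keep repeating the same commit message rules. This sketch turns them into the text of a SKILL.md. The skill name, description, rules, and render_skill helper are all hypothetical, and the helper assumes the name and description need no YAML quoting.

```python
def render_skill(name: str, description: str, rules: list[str]) -> str:
    """Hypothetical helper: format frontmatter plus a bulleted body."""
    # Assumption: name and description are plain values that need no quoting.
    body = "\n".join(f"- {rule}" for rule in rules)
    return f"---\nname: {name}\ndescription: {description}\n---\n{body}\n"


# Hypothetical rules you might otherwise retype in every conversation.
skill_md = render_skill(
    "commit-message",
    "Writes commit messages in our format. Use when committing changes.",
    [
        "Write the summary line in the imperative mood.",
        "Explain why the change was made in the body.",
    ],
)
print(skill_md)
```

The rules you used to repeat become the body, and the moment you used to repeat them becomes the "Use when" part of the description.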

Lesson reflection

  • Think about your most recent interactions with Claude Code. Which instructions did you find yourself repeating? How might a skill have saved you time?
  • Consider your team's workflow. Which standards or processes would benefit most from being encoded as skills?

What's next

In the next lesson, you'll create your first skill from scratch and learn how Claude Code discovers, matches, and loads skills behind the scenes.